# Commercial Counsel Plugin

In-house commercial contracts workflows: vendor agreement review, NDA triage, SaaS subscription review, renewal tracking, escalation routing, and business-stakeholder summaries. Everything is built around a team practice profile written by a cold-start interview, so the plugin learns *your* playbook, not a generic one.

**Every output is a draft for attorney review (cited, flagged, and gated), not a legal conclusion.** The plugin does the work: it reads the documents, applies your playbook, finds the issues, and drafts the memo. A lawyer reviews, verifies, and decides. Citations are tagged by source so you know which ones came from a research tool and which ones need checking. Privilege markers are applied conservatively so that privilege is not waived by accident. Consequential actions (filing, sending, executing) are gated behind explicit confirmation.

## Who this is for

| Role | Primary workflows |
|---|---|
| **Commercial counsel** | Vendor agreement review, escalation routing, stakeholder summaries |
| **Contracts manager / paralegal** | NDA triage, renewal tracking, first-pass review |
| **Procurement** | Renewal awareness, receiving stakeholder summaries |
| **Sales / BD** | Self-serve NDA triage before pinging legal |

## First run: the cold-start interview

On first use, the plugin runs a conversational, ten-minute interview to learn how your team actually works. It asks about your playbook positions, your escalation rules, and the thing that makes you groan when it hits your desk. Then it asks for 5–10 recent signed agreements (more is better; 20 gives a clearer pattern) so it can see which positions you actually sign.

It writes what it learns to `~/.claude/plugins/config/claude-for-legal/commercial-legal/CLAUDE.md`, a plain-English document about your team that every other skill reads before doing anything. To change behavior, you edit that prose rather than structured settings.

```
/commercial-legal:cold-start-interview
```

**Playbook side.** Early in setup, you'll be asked whether to build a **sales-side** playbook (you sell your product/service; you're the vendor; usually your paper), a **purchasing-side** playbook (you buy from vendors; you're the customer; usually their paper), or both. The answer flips nearly every playbook position (liability caps, indemnity direction, termination rights, IP ownership), so setup asks it up front. If you pick both, setup builds the sales-side playbook first; run `/commercial-legal:cold-start-interview --side purchasing` afterward to build the purchasing-side one. Your configuration holds both in parallel, and review skills check which side applies before reading the playbook.
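
A minimal sketch of that side check, assuming each playbook can be reduced to a lookup table. This is an illustration, not plugin code: `PLAYBOOKS`, `pick_playbook`, and the sample positions are hypothetical, and your real positions live in the practice profile.

```python
# Hypothetical positions for illustration only.
PLAYBOOKS = {
    "sales": {"paper": "ours", "liability_cap": "keep our exposure low"},
    "purchasing": {"paper": "theirs", "liability_cap": "keep vendor cap high"},
}

# Vendor role maps to the sales side, customer role to the purchasing side.
SIDE_FOR_ROLE = {"vendor": "sales", "customer": "purchasing"}


def pick_playbook(our_role, playbooks=PLAYBOOKS):
    """Hypothetical helper: return the playbook for our role in this deal."""
    side = SIDE_FOR_ROLE[our_role]
    if side not in playbooks:
        # Assumption: stop rather than review against the opposite side.
        raise LookupError(f"No {side}-side playbook configured")
    return playbooks[side]


print(pick_playbook("customer")["paper"])  # theirs
```

Stopping on a missing side matters because the other side's playbook would push each position in the wrong direction.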

## Commands

| Command | What it does |
|---|---|
| `/commercial-legal:cold-start-interview` | Run (or re-run) the cold-start interview |
| `/commercial-legal:review [file]` | Review a vendor agreement, NDA, or SaaS subscription against your playbook |
| `/commercial-legal:renewal-tracker` | Show what's renewing in the next 90 days and each cancel-by deadline |
| `/commercial-legal:escalation-flagger` | Route an issue to the right approver and draft the ask |
| `/commercial-legal:amendment-history [file(s)]` | Trace how a contract has changed across its base agreement and all amendments |
| `/commercial-legal:review-proposals` | Step through pending playbook update proposals from the `playbook-monitor` agent |
| `/commercial-legal:matter-workspace` | Manage matter workspaces (multi-client private practice only): new, list, switch, close, none |
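
One way to picture the routing that `escalation-flagger` performs is a rough sketch of an escalation matrix whose rows say who can approve which terms below what contract value. `Rule`, `MATRIX`, and `route` are hypothetical, and the thresholds and approver titles are sample values; your escalation rules come from the interview. The sketch leaves out automatic escalation triggers, which escalate regardless of dollar value.

```python
from dataclasses import dataclass


@dataclass(frozen=True)
class Rule:
    """Hypothetical matrix row: who may approve which terms below a value."""
    terms: str
    max_value: float
    approver: str


# Sample thresholds and titles.
MATRIX = [
    Rule("standard", 50_000, "Paralegal"),
    Rule("within_fallbacks", 500_000, "Counsel"),
]
FALLBACK = "GC"  # everything else


def route(terms, value):
    """Return the approver on the lowest threshold that still covers the value."""
    covering = [
        r for r in MATRIX
        if r.terms == terms and value < r.max_value
    ]
    if not covering:
        return FALLBACK
    return min(covering, key=lambda r: r.max_value).approver


print(route("within_fallbacks", 250_000))  # Counsel
```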

## Skills

| Skill | Purpose |
|---|---|
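| **cold-start-interview** | First-run interview that writes `~/.claude/plugins/config/claude-for-legal/commercial-legal/CLAUDE.md` |
| **review** | Reviews a vendor agreement, NDA, or SaaS subscription against your playbook |
| **review-proposals** | Steps through pending playbook update proposals from the `playbook-monitor` agent |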
| **vendor-agreement-review** | Full playbook-vs-contract deviation analysis with redlines |
| **nda-review** | Fast GREEN/YELLOW/RED triage so legal only reads the NDAs that need it |
| **saas-msa-review** | Subscription-specific overlay: auto-renewal, price escalation, data exit, SLAs |
| **renewal-tracker** | Keeps a register of cancel-by deadlines and surfaces the ones coming up |
| **escalation-flagger** | Matches issues to the escalation matrix and drafts the ask to the approver |
| **stakeholder-summary** | Two-paragraph business translation of a legal review |
| **amendment-history** | Summarizes changes across a base agreement and its amendments, or traces a specific provision to its current controlling language |
| **matter-workspace** | Creates, lists, switches, and closes matter workspaces for multi-client practices; isolates each client/matter so context does not leak across them |
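
Tracing a provision to its controlling language, as `amendment-history` does, can be sketched as a walk through the documents in effective-date order. This assumes a later document replaces the whole provision; `DOCUMENTS`, `trace`, the section numbers, and the terms are hypothetical.

```python
from datetime import date

# Hypothetical documents: (name, effective date, {section: language}).
DOCUMENTS = [
    ("Base MSA", date(2023, 1, 15), {"5.1": "Net 30", "9.2": "Mutual cap"}),
    ("Amendment 2", date(2024, 6, 1), {"5.1": "Net 60"}),
    ("Amendment 1", date(2023, 9, 1), {"5.1": "Net 45"}),
]


def trace(section, documents):
    """List every version of a section, oldest effective date first."""
    ordered = sorted(documents, key=lambda doc: doc[1])
    return [
        (name, clauses[section])
        for name, _, clauses in ordered
        if section in clauses
    ]


# Assumption: the latest version controls.
controlling = trace("5.1", DOCUMENTS)[-1]
print(controlling)  # ('Amendment 2', 'Net 60')
```

Partial edits and order-of-precedence clauses can break the latest-wins assumption, so the full history is worth keeping alongside the final entry.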

## Interactive commands vs. scheduled agents

The commands above run when you invoke them, while you're working a matter. The agents below run on their own cadence and catch what moves while you're not looking:

| Agent | What it watches | Default cadence |
|---|---|---|
| **renewal-watcher** | Renewal register; posts what's coming up in the next 90 days and red-flags cancel-by deadlines that are 0–13 days out | Weekly (Monday) |
| **deal-debrief** | Recently signed agreements; checks them for playbook deviations and prompts the attorney to log context while memory is fresh | Weekly (Monday) |
| **playbook-monitor** | Deviation log; proposes playbook updates when a clause has been overridden 5+ times in a rolling 12-month window | Data-triggered (after each deal-debrief) |
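
A minimal sketch of the `playbook-monitor` trigger, to show how old overrides drop out of the count. The threshold of 5 comes from the table; the sketch counts 12 months as 365 days, and `clauses_to_propose` and the sample `(clause, date)` entries are its own placeholders, not the format of the plugin's `deviation-log.yaml`.

```python
from collections import Counter
from datetime import date, timedelta

THRESHOLD = 5                 # overrides needed before proposing an update
WINDOW = timedelta(days=365)  # 12 months approximated as 365 days


def clauses_to_propose(log, today):
    """Hypothetical helper: clauses overridden THRESHOLD+ times in the window."""
    start = today - WINDOW
    counts = Counter(clause for clause, signed in log if start < signed <= today)
    return sorted(clause for clause, n in counts.items() if n >= THRESHOLD)


# Sample (clause, date) entries.
log = [("payment_terms", date(2025, m, 1)) for m in range(1, 6)]   # 5 in window
log += [("governing_law", date(2025, m, 1)) for m in range(1, 5)]  # 4 in window
log.append(("governing_law", date(2023, 12, 1)))                   # too old

print(clauses_to_propose(log, date(2025, 6, 2)))  # ['payment_terms']
```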

## Integrations

**Connect a research tool first; the citation guardrails depend on it.** Without one, every citation is tagged `[verify]`, and the reviewer note above each deliverable records that sources weren't verified. Skills work either way; a research tool (such as CourtListener) takes some of the verification work off your plate.
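
A small sketch of that tagging rule. The `[verify]` tag and the note wording are the plugin's; `tag_citations` and the placeholder citations are for illustration.

```python
def tag_citations(cites):
    """Hypothetical helper for when no research tool is connected."""
    tagged = [f"{c} [verify]" for c in cites]
    note = "Sources: not connected — cites from training knowledge, verify before relying"
    return note, tagged


note, tagged = tag_citations(["Cite A", "Cite B"])
print(tagged)  # ['Cite A [verify]', 'Cite B [verify]']
```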


The plugin ships with these connectors configured in `.mcp.json`:

- **Ironclad**: contract lifecycle management (CLM)
- **DocuSign**: signature status and envelope tracking
- **Slack**: search messages, read channels, find discussions (general-purpose)
- **Google Drive**: search, read, and fetch documents (general-purpose)

With a CLM connected, the plugin can check for prior agreements with the same counterparty during a review, bulk-load the renewal register, and create records with review memos attached.

With DocuSign connected, it can track signature status and route envelopes in approver order.

## Quick start

### 1. Get interviewed

```
/commercial-legal:cold-start-interview
```

Takes about ten minutes. Have 5–10 recent signed agreements ready to share (more is better; 20 gives a clearer pattern).

Your configuration is stored at `~/.claude/plugins/config/claude-for-legal/commercial-legal/CLAUDE.md` and survives plugin updates.

### 2. Review a contract

```
/commercial-legal:review vendor-msa.pdf
```

Output: a deviation-by-deviation memo against your playbook, with specific redline language and a named approver.
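
The shape of that memo can be sketched as one row per clause that differs from the playbook. This assumes the terms have already been extracted and can be compared by exact match, which real contract language rarely allows; `PLAYBOOK`, `find_deviations`, and all sample values are hypothetical.

```python
# Hypothetical playbook entries.
PLAYBOOK = {
    "payment_terms": {"position": "Net 45", "approver": "Finance lead"},
    "governing_law": {"position": "Delaware", "approver": "Commercial counsel"},
    "data_return": {"position": "30 days after exit", "approver": "Security lead"},
}


def find_deviations(contract, playbook):
    """Return one memo row per clause that is missing or off-playbook."""
    rows = []
    for clause, rule in playbook.items():
        found = contract.get(clause)
        if found == rule["position"]:
            continue  # assumption: exact match means no deviation
        if found is None:
            redline = f'Add "{rule["position"]}"'
        else:
            redline = f'Replace "{found}" with "{rule["position"]}"'
        rows.append({"clause": clause, "redline": redline, "approver": rule["approver"]})
    return rows


memo = find_deviations({"payment_terms": "Net 15", "governing_law": "Delaware"}, PLAYBOOK)
print(memo[0]["redline"])  # Replace "Net 15" with "Net 45"
```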

### 3. See what's renewing

```
/commercial-legal:renewal-tracker
```

Output: everything with a cancel-by deadline in the next 90 days, grouped by urgency.
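
A minimal sketch of the date arithmetic, counting the days from today to the cancel-by deadline. The 90-day horizon and the 0–13 day red-flag band (used by `renewal-watcher`) come from this README, and the 14–44 and 45–89 day bands come from the `renewal-tracker` skill; `group_by_urgency` and the sample register are placeholders.

```python
from datetime import date


def group_by_urgency(register, today):
    """Hypothetical helper. register rows are (name, renewal date, cancel-by date)."""
    groups = {"0-13": [], "14-44": [], "45-89": []}
    for name, renewal, cancel_by in register:
        days_left = (cancel_by - today).days
        if 0 <= days_left <= 13:
            groups["0-13"].append((name, cancel_by))
        elif 14 <= days_left <= 44:
            groups["14-44"].append((name, cancel_by))
        elif 45 <= days_left <= 89:
            groups["45-89"].append((name, cancel_by))
        # Past deadlines and those 90 or more days out are left out of this sketch.
    return groups


# Hypothetical register entries.
register = [
    ("Vendor A", date(2025, 4, 9), date(2025, 3, 10)),    # 9 days left
    ("Vendor B", date(2025, 6, 30), date(2025, 5, 1)),    # 61 days left
    ("Vendor C", date(2025, 12, 31), date(2025, 10, 2)),  # beyond the 90-day horizon
]
groups = group_by_urgency(register, date(2025, 3, 1))
```

Grouping on the cancel-by date rather than the renewal date is the point: Vendor A renews more than a month out, but its window closes in nine days.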

## How it learns

Your practice profile at `~/.claude/plugins/config/claude-for-legal/commercial-legal/CLAUDE.md` isn't static; it improves as you use the plugin. Skills tell you when an output relied on a default you should tune. The `playbook-monitor` agent proposes updates when the deals you sign diverge from your playbook. To update the profile yourself, re-run setup, edit the file directly, or tell a skill to record a new position.

## File structure

```
commercial-legal/
├── .claude-plugin/plugin.json
├── .mcp.json
├── CLAUDE.md                    # Team practice profile (your copy is stored under ~/.claude/plugins/config/)
├── README.md
├── agents/
│   ├── renewal-watcher.md
│   ├── deal-debrief.md
│   └── playbook-monitor.md
├── skills/
│   ├── cold-start-interview/
│   ├── review/
│   ├── review-proposals/
│   ├── vendor-agreement-review/
│   ├── nda-review/
│   ├── saas-msa-review/
│   ├── renewal-tracker/
│   │   └── references/renewal-register.yaml
│   ├── escalation-flagger/
│   ├── amendment-history/
│   ├── matter-workspace/
│   └── stakeholder-summary/
└── hooks/hooks.json
```

## Notes

- Unless told otherwise, reviews default to treating you as the **customer**. When you're the vendor, say so and the review flips to the sales-side positions.
- NDA triage is built for self-serve use by non-lawyers. GREEN means "route to signature." Triage does not negotiate terms.
- Renewal tracking only covers contracts that were reviewed through this plugin or bulk-loaded from your CLM. Contracts signed before you installed the plugin need a one-time scan.
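
One plausible way to model the NDA triage colors is a worst-finding-wins rule, sketched here. The three colors come from this README, and YELLOW for a term the playbook doesn't address comes from the `nda-review` skill; `RULES`, `triage`, and the finding names are hypothetical, since the real criteria come from your playbook.

```python
SEVERITY = {"GREEN": 0, "YELLOW": 1, "RED": 2}

# Hypothetical mapping from a finding to a color.
RULES = {
    "matches_playbook": "GREEN",
    "term_longer_than_playbook": "YELLOW",
    "embedded_non_solicit": "RED",
}


def triage(findings):
    """Return the most severe color across all findings."""
    # A term the playbook doesn't address is YELLOW: it needs a lawyer's eyes.
    colors = [RULES.get(f, "YELLOW") for f in findings]
    return max(colors, key=SEVERITY.get)


print(triage(["matches_playbook", "embedded_non_solicit"]))  # RED
```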
